# managed-agents/

Placeholder for `agent.yaml` templates targeting the Managed Agents API (`/v1/agents`). The templates are meant to carry the same skills as the plugins, deployed behind a customer's workflow engine instead of running in an interactive Claude Code session.

Nothing here yet.
